# The claim-extraction prompt

The claim-extraction step follows the prompt below and reads the report from a file. Because this skill's claim
checkers may use outside sources, each claim also gets a public restatement (the prompt's second paragraph).

## Claim extraction (the claims step; MAX_CLAIMS is the number your brief gives)

Extract the headline claims from this probability-of-technical-success forecast that a skeptical reader would want
checked: every bottom-line / summary / thesis bullet, every issue heading that asserts a fact, every quantitative fact
that carries a recommendation or an estimate (trial design facts, prior-phase results, placebo rates and attrition,
precedent effect sizes, attenuation factors, failure-mode rates, regulatory rules and timelines, costs), every stated
simulation parameter value with its justification (if the report has a model), and every recommendation. One entry per
checkable claim, verbatim text in `claim`, the surrounding 1-2 sentences in `context`, the section name, and the kind.
Up to MAX_CLAIMS claims, most decision-relevant first. Do not paraphrase.

The checkers work from public sources and never see the report, so for each claim also write `public_claim` and
`public_context`: the same checkable assertions restated so that they stand alone and nothing confidential leaves the
project (nothing that comes only from the person's request in question.md or the background they supplied in
intake/: a bar, a threshold, a definition of success or any other figure the request set is confidential). The trial,
the drug and every public fact keep their names and numbers exactly. If the claim's substance rests only on that
request or background, or is purely our own judgement with nothing public to check, set `sponsor_only` true.
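
The entry shape and the rules that can be checked mechanically might look like the minimal sketch below. The fields
`claim`, `context`, `public_claim`, `public_context` and `sponsor_only` come from the prompt; the section name and the
kind, which the prompt also asks for, are left out. The `Claim` class, the `check_claims` helper and the hand-collected
`confidential_terms` list are hypothetical.

```python
from dataclasses import dataclass


@dataclass
class Claim:
    """One extracted claim (hypothetical container for the fields the prompt names)."""
    claim: str            # verbatim text from the report
    context: str          # the surrounding 1-2 sentences
    public_claim: str     # standalone restatement with nothing confidential
    public_context: str   # standalone context with nothing confidential
    sponsor_only: bool = False  # true when nothing public can be checked


def _squash(text: str) -> str:
    """Collapse whitespace so that hard-wrapped lines still compare equal."""
    return " ".join(text.split())


def check_claims(claims, report, confidential_terms, max_claims):
    """Return a list of problems; an empty list means these checks passed.

    confidential_terms is an assumed input: strings collected by hand from
    question.md and intake/ that must not appear in the public fields.
    """
    problems = []
    if len(claims) > max_claims:
        problems.append(f"{len(claims)} claims exceed the limit of {max_claims}")
    flat_report = _squash(report)
    for i, entry in enumerate(claims):
        # "Do not paraphrase": the claim must occur in the report word for word.
        text = _squash(entry.claim)
        if not text or text not in flat_report:
            problems.append(f"claim {i}: not verbatim in the report")
        # Case-insensitive substring search over both public fields.
        public = _squash(f"{entry.public_claim} {entry.public_context}").casefold()
        for term in confidential_terms:
            if _squash(term).casefold() in public:
                problems.append(f"claim {i}: public fields contain {term!r}")
    return problems
```

A substring search only catches literal leaks. A confidential figure that has been reworded or converted to other
units would pass it, so the restatements still need a careful read.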

REPORT: the whole of report/claims_source.md (the report up to its first Appendix heading).
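
One way to cut a report at its first Appendix heading is sketched below, assuming the report is markdown with
`#`-style headings and the heading text starts with the word "Appendix". The `claims_source` helper is hypothetical
and is not necessarily how the file is produced.

```python
import re

# Assumption: an ATX heading (1-6 "#" characters) whose text starts with "Appendix".
APPENDIX_HEADING = re.compile(r"^#{1,6}[ \t]+Appendix\b", re.IGNORECASE | re.MULTILINE)


def claims_source(report: str) -> str:
    """Hypothetical helper: return the report up to its first Appendix heading."""
    match = APPENDIX_HEADING.search(report)
    # With no Appendix heading, the whole report is the source.
    return report if match is None else report[:match.start()]
```

Matching on the heading marker keeps an in-text mention such as "see Appendix A" from truncating the report early.
The pattern does not track code fences, so a fenced line that looks like an Appendix heading would also cut the text.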
