# How the prompts are filled

Helpers do not fill the placeholders in prompts/ by hand. scripts/ft_tools.py writes each step's whole prompt to a
file, with every {{placeholder}} filled from project.json and the files on disk. The step's brief names that file;
read it and follow it.

Where a prompt's file layout differs from this run's:
- Paths in the prompts are relative to the project folder (your brief gives its full path). A path written data/...
  means the same path in the project folder, without data/.
- The "intake" a prompt mentions is intake/notes/background.md here, when the person supplied background.
- Each checklist worker group's answer goes into analyses/<NCT>/groups.json (see the card step's brief); the tools then
  write analyses/<NCT>/items/*.json and groups/*.md.
- Each research answer is research/iterNN/qNN.json plus qNN.md, with the number check beside them as qNN.check.json.
- topics/<section>/SECTION.md is not written in this skill's runs; the integrator prompt allows for this ("may not
  exist").
- The documents the person supplied are in sources/docs/, listed in sources/INDEX.tsv. Any other document folder a
  prompt names does not exist in this run.
- Paper requests go in the paper_requests field as the prompts say; the run lists them in its closing note instead of
  sending them anywhere.
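
The data/ rule and the research file names above can be sketched as two small functions. The function names are
hypothetical; the project folder shown is /mnt/session/outputs/work/project, and your brief gives its full path.

```python
from pathlib import PurePosixPath


def resolve_prompt_path(project, written):
    """Hypothetical helper: map a path written in a prompt to its place in the project folder."""
    parts = PurePosixPath(written).parts
    # Only a leading data/ segment is dropped; "data" deeper in the path is kept.
    if parts[:1] == ("data",):
        parts = parts[1:]
    return PurePosixPath(project, *parts)


def research_files(project, iteration, question):
    """Hypothetical helper: return the .json, .check.json and .md paths for one research answer."""
    folder = PurePosixPath(project, "research", f"iter{iteration}")
    stem = f"q{question}"
    return [folder / (stem + suffix) for suffix in (".json", ".check.json", ".md")]


PROJECT = "/mnt/session/outputs/work/project"  # your brief gives the full path
print(resolve_prompt_path(PROJECT, "data/sources/INDEX.tsv"))  # /mnt/session/outputs/work/project/sources/INDEX.tsv
print(research_files(PROJECT, "NN", "NN")[1])  # /mnt/session/outputs/work/project/research/iterNN/qNN.check.json
```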
