# Sources: what each step may use, and how

The person decided at launch what this run may use. There are two kinds of source, and a run may have either or both:
- **The run's files** (attached to the task, or packed into the skill's data/ folder). Registry records are under
  raw/ctgov/ and documents (papers, protocols, regulatory documents) under sources/docs/, listed in sources/INDEX.tsv.
  Every step may use them, and a files-only run uses nothing else. Your prompt starts with a note on the local source
  library. When the run has no outside source, it also has a note saying that you have the project files only. In
  that case, use the files wherever the prompt says to search the web or query a connector, and record what is
  missing as a gap.
- **Outside tools the person allowed**, quoted in your brief as "Data access the person allowed": a registry or
  literature connector of their organization, or the task's web search and web fetch, only where the person said
  their organization permits them for this work. Use exactly those and no other, even if you have more tools.

A search query is text sent outside, so never put anything from the person's background (intake/) into a query or a
fetched URL, whatever your step is. The trial being forecast and its drug are public, and may be named freely, unless
project.json's asset.public is false; then follow the confidentiality rule your prompt states.
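
A minimal sketch of a local check before a query or URL goes out. It assumes you have collected a list of terms from
intake/ yourself. The function name, the term and the URL are hypothetical.

```python
import re
from urllib.parse import unquote_plus


def leaked_terms(text, private_terms):
    """Return the private terms found in a query or URL (hypothetical helper)."""
    # Decode first, so a term written as "a+b" or "a%20b" in a URL is still seen.
    decoded = unquote_plus(text)
    hits = []
    for term in private_terms:
        # Match the whole term, ignoring case, and not as part of a longer word.
        pattern = r"(?<!\w)" + re.escape(term) + r"(?!\w)"
        if re.search(pattern, decoded, re.IGNORECASE):
            hits.append(term)
    return hits


private = ["Project Falcon"]  # made-up term, standing in for text from intake/
print(leaked_terms("asthma phase 3 completed trial NCT", private))
print(leaked_terms("https://example.org/?q=project+falcon+asthma", private))
```

A check like this finds literal matches only. It misses a paraphrase of the background, and it does not replace the
confidentiality rule for a non-public asset.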

The prompts in prompts/ name particular tools: connectors called clinical_trials and pubmed (and biorxiv, chembl and
fda), and tools called WebSearch and web_fetch. Your task may have none of these. Map each name onto what you are
allowed to use:
- "clinical_trials MCP" or "clinical_trials connector": an allowed registry connector (its tool names may differ);
  otherwise the registry's API v2 (below) through web_fetch, if allowed; otherwise the run's records (from its files,
  or built from web search as described below).
- "pubmed MCP" or "pubmed connector": an allowed literature connector; otherwise web_search / web_fetch of PubMed and
  journal pages, if allowed; otherwise the attached documents.
- "WebSearch": web_search, if allowed. "{{fetch_tools}}" or web_fetch: web_fetch, if allowed.
- biorxiv, chembl, fda connectors: only if allowed.

Read, Grep and Glob in the prompts mean your own file tools (read a file, search file contents, list files by
pattern), or bash with cat, grep and ls if you have no such tools. If a prompt names any other tool you do not have or
may not use, skip it. Never fill a gap from memory as if it came from a source: say what is missing in the gaps field
and, when a specific paper would settle it, list that paper in paper_requests.
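
The mapping of outside tool names amounts to an ordered fallback, which can be sketched as follows. The labels
registry_connector, literature_connector, run_records and attached_documents are hypothetical, as is the function
name. The local file tools (Read, Grep, Glob) are left out.

```python
# For each name a prompt uses: tiers of outside tools, in order of preference.
# The *_connector labels are hypothetical stand-ins for whatever the person allowed.
ROUTES = {
    "clinical_trials": [["registry_connector"], ["web_fetch"]],
    "pubmed": [["literature_connector"], ["web_search", "web_fetch"]],
    "WebSearch": [["web_search"]],
    "{{fetch_tools}}": [["web_fetch"]],
}

# Local sources used when no outside tier is allowed (hypothetical labels).
FALLBACK = {"clinical_trials": ["run_records"], "pubmed": ["attached_documents"]}


def resolve(name, allowed):
    """Return what to use for a tool name; an empty list means skip it."""
    # A name not in ROUTES (web_fetch, biorxiv, chembl, fda) maps only to itself.
    for tier in ROUTES.get(name, [[name]]):
        usable = [tool for tool in tier if tool in allowed]
        if usable:
            return usable
    return FALLBACK.get(name, [])


print(resolve("clinical_trials", {"web_fetch"}))
print(resolve("pubmed", set()))
print(resolve("chembl", {"web_search"}))
```

The allowed set comes from "Data access the person allowed" in your brief, not from the tools you happen to have.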

Never reach websites from code (curl, python, or any other command): outside sources come only through the tools the
person allowed.

## Registry searches (the search step; only in runs with an outside registry route)

registry/queries.json lists each group's queries. Each query has params (condition or intervention, status, phase,
study_type, advanced_query in the registry's AREA[...] syntax) and a ready-made api_url. Run each query by the first
of these routes that you are allowed to use:
1. Connector: call its search tool with the same filters (condition or intervention, the statuses, the phases, the
   date range from advanced_query), asking for as many results as the group keeps (its cap). If it cannot apply a
   filter, say so in the query's note.
2. web_fetch of api_url: the URL asks only for NCT ids (fields=NCTId), at most as many as the group keeps (pageSize),
   and the total (countTotal=true). The answer is JSON: studies[].protocolSection.identificationModule.nctId and
   totalCount. One page is enough: the run keeps at most that many ids per group, so do not follow nextPageToken.
3. web_search alone cannot list a registry search completely. Use it only as "Records and searches built from web
   search" (below) says, when your brief tells you to build the list from web search (a run with no registry route).

Record only ids that appeared in a tool result. Put the source you used in "source" and the registry's total in "total".
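
A minimal sketch of reading the answer from route 2. It works on text that web_fetch has already returned and makes
no request itself. The function name and the sample answer are placeholders.

```python
import json


def summarize_search(body, cap):
    """Read the NCT ids and the total from one page of the registry's JSON answer (hypothetical helper)."""
    data = json.loads(body)
    ids = [
        study["protocolSection"]["identificationModule"]["nctId"]
        for study in data.get("studies", [])
    ]
    # nextPageToken is ignored: the run keeps at most `cap` ids per group.
    return ids[:cap], data.get("totalCount")


# Made-up answer with placeholder ids, shaped like the response described above.
sample = json.dumps({
    "totalCount": 57,
    "studies": [
        {"protocolSection": {"identificationModule": {"nctId": "NCT01234567"}}},
        {"protocolSection": {"identificationModule": {"nctId": "NCT07654321"}}},
    ],
    "nextPageToken": "placeholder",
})
ids, total = summarize_search(sample, cap=2)
print(ids, total)
```

"total" keeps the registry's own count, so it can be larger than the number of ids recorded.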

## Registry records (only in runs with an outside registry route; otherwise the attached records are used)

Get each record by the first of these routes that you are allowed to use:
1. Connector: call its get-trial-details tool for the NCT id.
2. web_fetch of the trial's record_url from the batch file: the registry's API v2 record, limited to the fields the
   record shape needs. If that address returns an error, fetch
   https://clinicaltrials.gov/api/v2/studies/<NCT>?format=json (the whole record) instead, and say so in your step's
   problem field.

Write raw/ctgov/<NCT>.json in the trial_record shape of reference/schemas.json, with fetched_at from the command
date -u +%Y-%m-%dT%H:%M:%SZ run right after the fetch. Copy values exactly: dates as the registry gives them
(YYYY-MM-DD or YYYY-MM), status in the registry's upper-case form (RECRUITING, COMPLETED, ...), and phases as a list
(["PHASE2"]). Keep every site's facility, city and country for trials that are recruiting, not yet recruiting,
enrolling by invitation or active, because the competitive-landscape tables come from them. You may instead save a
fetched API v2 study object unchanged as the file's "trial" value; the tools convert it.
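
A minimal sketch of saving a study object unchanged, with a check that sites are present where they are needed. It
assumes the object is already fetched and writes only "fetched_at" and "trial"; reference/schemas.json decides the
full shape. The function names and the sample study are hypothetical, and reading "active" as the registry status
ACTIVE_NOT_RECRUITING is an assumption.

```python
import json
import tempfile
from datetime import datetime
from pathlib import Path

# Statuses whose sites must be kept. Assumption: "active" means ACTIVE_NOT_RECRUITING.
KEEP_SITES = {
    "RECRUITING", "NOT_YET_RECRUITING", "ENROLLING_BY_INVITATION", "ACTIVE_NOT_RECRUITING",
}


def sites_missing(study):
    """True if the status calls for sites but the object lists none (hypothetical helper)."""
    protocol = study["protocolSection"]
    status = protocol.get("statusModule", {}).get("overallStatus")
    locations = protocol.get("contactsLocationsModule", {}).get("locations", [])
    return status in KEEP_SITES and not locations


def save_record(study, fetched_at, root):
    """Write raw/ctgov/<NCT>.json under root and return its path (hypothetical helper)."""
    # Raises ValueError unless fetched_at has the format the date command prints.
    datetime.strptime(fetched_at, "%Y-%m-%dT%H:%M:%SZ")
    nct = study["protocolSection"]["identificationModule"]["nctId"]
    path = Path(root) / "raw" / "ctgov" / f"{nct}.json"
    path.parent.mkdir(parents=True, exist_ok=True)
    # Assumption: other keys required by the trial_record shape are omitted here.
    record = {"fetched_at": fetched_at, "trial": study}
    path.write_text(json.dumps(record, indent=2), encoding="utf-8")
    return path


# Made-up study object with a placeholder id.
study = {"protocolSection": {
    "identificationModule": {"nctId": "NCT01234567"},
    "statusModule": {"overallStatus": "RECRUITING"},
}}
with tempfile.TemporaryDirectory() as root:
    path = save_record(study, "2025-01-31T12:00:00Z", root)
    saved = json.loads(path.read_text(encoding="utf-8"))
print(path.name, sites_missing(study))
```

fetched_at is passed in rather than computed, so it records the time of the fetch and not the time the file was
written.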

## Records and searches built from web search (only in a run with no registry route)

When the run has no registry connector and no web fetch but may use web search, the registry facts come from web
search results instead, as far as those results state them. Everything built this way is marked, and the report says
so.
- A trial's record: search for its NCT id, and for its acronym or title once you know them. Fill only the fields a
  search result states (prefer the registry's own page text when a result shows it, then the sponsor's releases and
  publications), copying values as given; leave every other field null or []. Write the record in the trial_record
  shape with
  "source": "web search (not the registry)", "fetched_at" as usual, and "field_sources": for each field you filled,
  the URL(s) that state it. Write "found": false only if no result shows that the trial exists.
- A group's search: run a few searches for the query's condition or drug with its status and phase (for example
  "<condition> phase 3 completed trial NCT"), and list only NCT ids that appear in the results. Use "source": "web
  search", "total": null, and a note saying the list is incomplete.

## Literature and other documents

Cite every fact inline as the prompts say: [NCT01234567], [PMID 12345678], [DOI 10.xxxx/yyyy] or [URL https://...].
Registry facts cite the NCT id. An attached document with no identifier of its own is cited by its path,
[URL sources/docs/<name>]. A fact with no source you can cite does not go in.
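
A minimal sketch that flags facts with no citation in one of these forms. The pattern, the function name and the
sample sentences are assumptions made for illustration.

```python
import re

# Assumption: one alternative per citation form listed above.
CITATION = re.compile(
    r"\[(?:"
    r"NCT\d{8}"                                 # registry id
    r"|PMID \d+"                                # PubMed id
    r"|DOI 10\.[^\s/\]]+/[^\s\]]+"              # DOI prefix/suffix
    r"|URL (?:https?://|sources/docs/)[^\]]+"   # web page or attached document
    r")\]"
)


def uncited(facts):
    """Return the facts that carry no inline citation (hypothetical helper)."""
    return [fact for fact in facts if not CITATION.search(fact)]


# Made-up sentences with placeholder identifiers.
facts = [
    "The trial is recruiting [NCT01234567].",
    "The protocol names one primary endpoint [URL sources/docs/example.pdf].",
    "The drug is well tolerated.",
]
print(uncited(facts))
```

This checks only the form of a citation. Whether the source states the fact still has to be checked by reading it.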
